Agents and products

Pay for partner platforms with budget you’ve already approved, or link your billing directly.

Customer stories

How CodeRabbit, Power Digital, and ThoughtSpot scale with Snowflake and Vercel on Claude Marketplace.

10 products

Chainguard

Secure your software supply chain with Chainguard, the trusted source for open source, built for engineers and AI agents.

Checkmarx

Find, prioritize, and fix vulnerabilities faster, with Claude-powered agents built for security and engineering teams.

CrowdStrike® Charlotte AI™

Accelerate outcomes with autonomous intelligence fueled by world-class expertise.

Cyera

Trust everything your AI can see and do. Secure your agents from the data layer up.

Doppel

Stop phishing against your people and AI agents before it becomes a breach, with an agentic social engineering defense platform.

Rubrik Code Guardian

Find the attack paths in your code that matter, and fix them first.

Runlayer

Discover, secure, and manage AI clients across your enterprise.

Tanium Cloud

Real-time visibility and control across every endpoint.

Tenable Hexa AI

Automate complex security workflows and transform exposure intelligence into continuous action.

Tines 3B

Build, deploy, and operationalize AI software securely, with enterprise-wide visibility and control.

The agents and products listed above are Claude-powered software from our partners. If you're eligible, you can put a portion of your Anthropic commitment toward purchases from participating partners. Some products also support linked billing, where Anthropic bills you directly for the Claude usage inside them.

You can use your Anthropic commitment in two ways: Claude Marketplace purchases and linked billing.

Marketplace purchases: Eligible organizations with an Anthropic commitment can put a portion of it toward eligible agents and products on this page. The spend comes from budget you've already approved, so there's no new budget request.

Buying through Claude Marketplace is in limited preview. Talk to your account team or select “Request to buy” to see if you're eligible.

Linked billing: If a product supports linked billing and Anthropic bills your Claude Platform organization directly, you can link your organization in the product. Anthropic then bills you directly for the Claude usage, which can count toward your commitment. Linked billing is in beta and is separate from Marketplace purchases.

Marketplace purchases and linked billing can both use your commitment, but they pay for different things. When you buy through Claude Marketplace, your commitment goes toward the partner's product. With linked billing, Anthropic bills your Claude Platform organization directly for the Claude usage inside that product, and any subscription the product charges is billed separately.

To buy through Claude Marketplace, select “Request to buy” or contact your account team to check if you're eligible. If you are, your purchases count toward a portion of your Anthropic commitment.

If you're eligible, you may also be able to expand or upgrade through Claude Marketplace. Talk to your account team to see what qualifies.

Linked billing lets you pay for Claude usage in a partner's product from your own Claude Platform organization, without sharing an API key. An Admin or Billing member approves the link once for your organization, and you can set a spend limit or unlink at any time. Linked billing is in beta.

With linked billing, usage is billed to your Claude Platform organization under your existing billing terms. You can use an existing Anthropic commitment or pay as you go. Some promotional credits can't be used.

To set up linked billing, go to the partner's product and choose to link your Claude organization. Sign in to Claude, set a monthly spend limit if you want one, and approve the link. You need the Admin or Billing role to approve. You can change the limit or unlink on the Linked platforms page in the Claude Console.

To use linked billing, your Claude Platform organization must be billed directly by Anthropic. Claude subscription plans (Pro, Max, Ultra, Team, and Enterprise) and organizations billed through a cloud provider can't use it. Don't link if you need HIPAA, FERPA, or customer-managed encryption key (CMEK) coverage for this usage. Requests run in the partner's organization, so your data retention settings (including zero data retention) don't apply.
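
These requirements can be sketched as a short checklist that separates reasons not to link from caveats to review. This is a minimal sketch, assuming you record these facts about your organization yourself. The class, fields, billing labels, and function name are hypothetical and are not part of any Anthropic API.

```python
from dataclasses import dataclass, field

# Coverage types that mean you shouldn't link if you need them for this usage.
UNSUPPORTED_COVERAGE = {"HIPAA", "FERPA", "CMEK"}


@dataclass
class Organization:
    """Hypothetical record of your own organization's billing and compliance facts."""

    # Assumed labels: "anthropic_direct", "cloud_provider", or "subscription_plan".
    billed_via: str
    required_coverage: set = field(default_factory=set)
    relies_on_retention_settings: bool = False


def review_linked_billing(org: Organization) -> tuple:
    """Hypothetical helper that returns a (blockers, warnings) pair of lists."""
    blockers = []
    warnings = []

    # Only Claude Platform organizations billed directly by Anthropic qualify.
    if org.billed_via != "anthropic_direct":
        blockers.append("not billed directly by Anthropic")

    # Each required coverage type in the unsupported set is a reason not to link.
    for item in sorted(org.required_coverage & UNSUPPORTED_COVERAGE):
        blockers.append(f"{item} coverage is needed")

    # Requests run in the partner's organization, so retention settings don't apply.
    if org.relies_on_retention_settings:
        warnings.append("your data retention settings won't apply")

    return blockers, warnings


example = Organization("anthropic_direct", {"HIPAA"}, relies_on_retention_settings=True)
print(review_linked_billing(example))
```

The sketch treats data retention as a warning rather than a blocker because it changes how your data is handled without being listed as an eligibility requirement.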

To be listed on Claude Marketplace, submit your product, and our team will review it for eligibility. We list Claude-powered products built for the needs of enterprise customers.

To support linked billing (currently in beta) in your product, read the docs, then create an OAuth app in the Claude Console. Unless your organization has invoiced billing, Anthropic reviews your app before it goes live.