Service partners

Bring in certified experts to roll Claude out across your entire organization.

Global Premier partners

Accenture: Accenture is a global professional services leader helping enterprises reinvent with AI, cloud, and digital technologies. With deep industry expertise and 779,000 talented people, Accenture delivers innovation at scale, creating measurable value through strategy, consulting, technology, and operations worldwide.
Global Premier
Bain & Company: Bain & Company is a global consultancy that helps the world’s most ambitious change makers define the future and achieve extraordinary results.
Global Premier
Boston Consulting Group: Boston Consulting Group bridges the gap between ambition and outcomes for the world's leading companies and organizations. We are built for this era of unprecedented change, bringing strategic clarity rooted in over 60 years of deep domain knowledge, combined with applied AI shaped by our practitioners.
Global Premier
Capgemini: Capgemini is an AI-powered global business and technology transformation partner, delivering tangible business value. We imagine the future of organizations and make it real with AI, technology and people. With nearly 60 years’ heritage and 420,000 team members in 50+ countries, Capgemini delivers end-to-end services across strategy, technology, design, engineering and operations.
Global Premier
Cognizant: Cognizant engineers modern businesses. We help our clients modernize technology, reimagine processes and transform experiences so they can stay ahead in our fast-changing world. Together, we're improving everyday life.
Global Premier
Deloitte: Deloitte provides industry-leading audit, consulting, tax and advisory services to many of the world’s most admired brands, including nearly 90% of the Fortune 500® and more than 8,500 U.S.-based private companies.
Global Premier

Preferred partners

Aivar Innovations Private Limited: Aivar Innovations is a co-build AI studio that takes enterprises beyond pilots to production, building governed agentic systems, enterprise AI, and cloud-native platforms with built-in compliance for BFSI, healthcare, and other regulated industries.
Preferred
Bounteous: Bounteous is a global AI services firm where agentic engineering and human experience converge to deliver transformative business outcomes for the enterprise. We help organizations design, build, and scale AI-driven products, platforms, and processes. With more than 5,000 team members worldwide, Bounteous delivers AI that sticks, powering adoption and outcomes that move organizations forward.
Preferred
Caylent: Caylent is the operating partner customers trust to build, run, and evolve intelligent systems at scale. As an AWS Premier Tier Services Partner, Anthropic Preferred Services Partner, and AWS Managed Services Provider, Caylent combines deep Anthropic and AWS expertise, proprietary accelerators, and an agentic delivery system to move organizations from ideas to impact, faster.
Preferred
CI&T: We combine business strategy, AI-native execution, and intellectual property (IP)-based solutions to transform ambition into measurable business impact. We stand by our clients throughout execution and beyond, building results that truly matter, together, with every decision. 30+ years navigating change; 8,000+ CI&Ters worldwide; 25+ countries; 100+ major companies served.
Preferred
Classmethod: Japanese cloud integrator with expertise in AWS, big data, mobile and AI, delivering consulting, design and development.
Preferred
Reseller
Entelect (opens in new tab)Entelect delivers mission-critical technology outcomes while helping customers build stronger engineering & delivery capabilities, with a level of dedication that makes every customer feel like our only one. With CIOs and technology leaders requiring accelerated software delivery, Entelect helps them establish the strategy, governance & implementation of AI applied engineering within their teams
Preferred

Select partners

10Clouds Financial Institutions: 10Clouds Financial Institutions is an enterprise AI company helping financial institutions and e-commerce organizations deploy Claude-powered solutions in production. Through our proprietary AIConsole platform and team of 100+ AI, banking, and technology experts, we enable enterprises to launch AI agents, AI workflows, and agentic commerce solutions at scale.
Select
10K Advisors: 10K is a Claude and Salesforce consultancy, founded in 2016. We help companies turn AI from promise into production, backed by a decade of enterprise delivery.
Select
28Stone Consulting: 28Stone, founded in 2011, builds custom software for capital markets and financial services, from electronic and hybrid trading platforms to legacy system modernization and migration, for sell-side, buy-side, market venues, and brokers.
Select
3Pillar Global: 3Pillar Global provides technology consulting and full-lifecycle software development for high-growth companies, working at the intersection of product engineering and cognitive computing to deliver intelligent software, data and AI, and cloud solutions.
Select
A.Team: A.Team builds intelligence systems that embed into your existing workflows, learn from your decisions, and get smarter with every business cycle.
Select
Accedia (Partner): Accedia is a European AI & custom software development company. Founded in 2012, the company has established itself as a trusted technology partner for clients across 20 countries on 5 continents.
Select

All partners

420 partners

10Clouds Financial Institutions
Select
10K Advisors
Select
28Stone Consulting
Select
3Pillar Global
Select
A.Team
Select
Accedia (Partner)
Select
Accelerize360 Inc: Accelerize360 is a Salesforce and Snowflake consultancy that helps businesses harness trusted data and strengthen customer relationships, from data innovation and customer segmentation to AI agents built on reliable data.
Select
Accenture
Global Premier
Accion Labs: Accion Labs is an AI-led innovation engineering company that helps enterprises build, modernize, and operate software and digital platforms. We combine AI, data, cloud, automation, and digital engineering to deliver secure, scalable solutions that accelerate business transformation.
Select
Accordion: Financial consulting firm working with private equity sponsors and the finance teams of their portfolio companies.
Select
Adaptavist: The Adaptavist Group is a Select partner in the Claude Partner Network and is itself a Claude customer. We help enterprises move from AI experiments to governed, production use of Claude, connected to the tools their teams already use, such as Atlassian, GitLab and AWS. Founded in 2005, we serve half the Fortune 500.
Select
adesso SE: adesso SE is one of Germany's largest IT service providers, with more than 11,300 employees across the DACH region and Europe. As an Anthropic partner, adesso combines 25+ years of industry expertise with agentic software engineering built on Claude.
Select